# CoCounsel Legal

CoCounsel Legal brings Westlaw Deep Research into Claude for CoCounsel Legal subscribers. Run jurisdiction-specific legal research across U.S. federal and state law and receive fully cited reports with Westlaw and Practical Law source links. Deep Research reports cite case law, statutes, regulations, administrative materials, Practical Law, secondary sources, and current awareness content, and you can ask follow-up questions in the same conversation. The connector initially supports Westlaw Deep Research and will expand to additional CoCounsel Legal capabilities over time.

- Run Westlaw Deep Research and receive fully cited reports with linked citations to Westlaw and Practical Law sources.
- Research a legal question in up to three U.S. jurisdictions in a single research run.
- Return to a completed CoCounsel Legal research conversation and retrieve the report later.
- Ask follow-up questions in the same conversation without restarting research.

## Example Use Cases

1. Research how California courts have treated non-compete agreements for executive employees since 2020.
2. I asked you to research California non-competes earlier. Can you now retrieve the full report?
3. Follow up on that research: how does Texas law differ on executive non-competes for the same period?

## When to Use

Use CoCounsel Legal for any question answerable from case law, statutes, regulations, administrative materials, secondary sources, Practical Law documents, and current awareness content (including JD Supra). Examples include:

- How courts have ruled on an issue or what authority supports or challenges a position
- The elements or defenses of a claim, or the governing standard for an issue in a particular jurisdiction
- How a statute, regulation, or doctrine is being interpreted and applied
- The arguments on both sides of an unsettled question

## When Not to Use

- Retrieving the full text of a specific document
- Summarizing what a specific statute, regulation, or treatise says on its own (e.g., "what does the California Evidence Code say about hearsay?" or "what does Wright & Miller say about Rule 11?")
- Analytics requests ("How often has Justice Scalia ruled in favor of...?")
- Calculations ("What is the last possible filing date if...?")
- Outcome predictions ("How likely is the plaintiff to prevail on summary judgment?")
- Identifying causes of action a client could bring (the skill researches what the law says, not whether a given set of facts states a claim)
- Applying law to a specific fact pattern or scenario (the skill researches legal questions in the abstract, not how the law would resolve your facts)
- Drafting legal documents, forms, or templates
- Information about specific judges, attorneys, or parties
- Foreign or non-U.S. law
- Commands to execute tasks ("Send me an email about X case")
- General legal definitions that don't require current authority
- Comparisons across more than three jurisdictions
- Boolean search queries (the tool expects natural language)


## Links

- **Documentation:** https://legal-mcp.thomsonreuters.com/docs/connector-guide
- **Support:** cocounselsupport@tr.com
