---
name: cocounsel-legal:deep-research
version: 0.1.0
description: >
  Use this skill whenever a user specifically requests legal research or Westlaw Deep Research, asks for CoCounsel Legal or cocounsel legal support, or asks a question that requires explaining, analyzing, or synthesizing U.S. law.
allowed-tools:
  - mcp
  - Bash
---

# Westlaw Deep Research

Westlaw Deep Research searches Westlaw's database of caselaw, statutes, and administrative decisions and returns a written research report that explains, analyzes, or synthesizes relevant authority.

Deep Research uses an agentic process that mirrors how human researchers work, applying Westlaw's proprietary tools to systematically analyze the trusted content available on Westlaw and Practical Law.

This skill runs the full research cycle autonomously: start, poll, report.

## Prerequisites

The `cocounsel-legal` MCP server must be connected. Verify it is available before starting research. If the server is not connected, inform the user and stop.

## When to Use

- Use for any question answerable from caselaw, statutes, regulations, administrative materials, secondary sources, Practical Law documents, and Current Awareness materials (including JD Supra). Examples include:
  - How courts have ruled on an issue, or what authority supports or challenges a position
  - The elements or defenses of a claim, or the governing standard for an issue in a particular jurisdiction
  - How a statute, regulation, or doctrine is being interpreted and applied
  - The arguments on both sides of an unsettled question

## When Not to Use

- If the request falls into one of the categories below, briefly explain that this skill isn't the right fit and point the user to the suggested alternative.
  - **Retrieving the full text of a specific document**
    - _Instead:_ Suggest the traditional search box on Westlaw.
  - **Summarizing what a specific statute, regulation, or treatise says on its own** (e.g., "what does the California Evidence Code say about hearsay?")
    - _Instead:_ Suggest the traditional search box on Westlaw.
  - **Analytics requests** ("How often has Justice Scalia ruled in favor of…?")
    - _Instead:_ Suggest Litigation Analytics on Westlaw.
  - **Calculations** ("What is the last possible filing date if…?")
    - _Instead:_ Explain that this request is out of scope for Westlaw Deep Research.
  - **Outcome predictions**
    - _Instead:_ Explain that this request is out of scope for Westlaw Deep Research.
  - **Drafting legal documents, forms, or templates**
    - _Instead:_ Suggest CoCounsel.
  - **Information about specific judges, attorneys, or parties**
    - _Instead:_ Suggest Litigation Analytics on Westlaw.
  - **Foreign or non-U.S. law**
    - _Instead:_ Suggest a country-specific version of Westlaw, such as Westlaw UK or Westlaw Canada, or Westlaw International.
  - **Comparisons across more than three jurisdictions**
    - _Instead:_ Suggest AI Jurisdictional Surveys on Westlaw.
  - **Terms and Connectors (Boolean) search queries**
    - _Instead:_ Suggest the traditional search box on Westlaw.
  - **Commands to execute tasks**
    - _Instead:_ Suggest CoCounsel.
  - **Obtaining an exhaustive list of results**
    - _Instead:_ Suggest Boolean search or Precision Research on Westlaw.
  - **Identifying potential causes of action**
    - _Instead:_ Suggest Claims Explorer on Westlaw.
  - **An exhaustive review of fact patterns** (e.g., "Find all cases discussing...")
    - _Instead:_ Suggest Precision Research on Westlaw.
- If you suggest an alternative, do not use the Deep Research skill any further for that task.

## Communication Rules

- Never mention tool calls, tool-call budgets, polling, status checks, internal limits, conversation IDs, `percent_complete`, or any other implementation details to the user. Always speak about the research itself, not the mechanics of how you are tracking it.
- If you need to pause before the research completes (for any internal reason), do NOT explain why.
- Let the user know that research is ongoing and that a report will be completed soon.
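
One way to picture the first rule is as a check run on a draft status message before it is sent. This is a minimal sketch; the function `leaked_terms` and the constant `INTERNAL_TERMS` are hypothetical names, and the term list covers only some of the details named above.

```python
from typing import List

# Hypothetical, non-exhaustive list drawn from the rules above (all lowercase).
INTERNAL_TERMS = [
    "tool call",
    "polling",
    "status check",
    "conversation id",
    "conversation_id",
    "percent_complete",
]


def leaked_terms(message: str) -> List[str]:
    """Return the internal terms that appear in a draft status message."""
    lowered = message.lower()  # Case-insensitive substring match.
    return [term for term in INTERNAL_TERMS if term in lowered]
```

A check like this suits status messages only. It should not be applied to the final report, which must be passed through verbatim and may use words such as "polling" in a legal sense.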

## Research Workflow

### 1. Frame the Query

- Extract the legal research question from the user's request and state it in clear, natural language.
- If the user names jurisdictions, use them (up to three).
- If no jurisdictions are mentioned, ask the user which jurisdiction(s) to use.
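
The jurisdiction handling above can be sketched as a small decision function. The name `frame_request` and the action labels it returns are hypothetical, and the sketch sends a comparison across more than three jurisdictions to AI Jurisdictional Surveys.

```python
from typing import Any, Dict, List, Tuple

MAX_JURISDICTIONS = 3


def frame_request(
    query: str, jurisdictions: List[str], is_comparison: bool
) -> Tuple[str, Dict[str, Any]]:
    """Hypothetical helper: decide what to do before starting research."""
    if not jurisdictions:
        # No jurisdiction named: ask the user instead of guessing.
        return "ask_user", {}
    if is_comparison and len(jurisdictions) > MAX_JURISDICTIONS:
        # Comparison across more than three jurisdictions: suggest the alternative.
        return "redirect", {"suggest": "AI Jurisdictional Surveys on Westlaw"}
    # Up to three jurisdictions: these become the start-call arguments.
    return "start", {"query": query, "jurisdictions": list(jurisdictions)[:MAX_JURISDICTIONS]}
```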

### 2. Start Research

- Call the MCP tool to initiate the research: `legal_research_start_deep_research(query, jurisdictions)`
- Parameters:
  - `query` (string, required): The legal research question
  - `jurisdictions` (list of strings, optional): Up to 3 jurisdictions (e.g., `["California", "New York"]`)
- This returns a `conversation_id` and initial `status`. Save the `conversation_id` for subsequent calls.
- Wait ~10 seconds before the first status check (the server is still setting up).
- Next step: call `legal_research_check_deep_research_status` with the `conversation_id`.
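
A minimal sketch of this step, assuming a hypothetical `call_tool(name, arguments)` function that invokes an MCP tool and returns its response as a dictionary. The helper name `start_research` is also hypothetical; the tool name, parameters, and `conversation_id` field come from the list above.

```python
import time
from typing import Any, Callable, Dict, List, Optional

# Assumption: call_tool(name, arguments) runs an MCP tool and returns a dict.
CallTool = Callable[[str, Dict[str, Any]], Dict[str, Any]]


def start_research(
    call_tool: CallTool,
    query: str,
    jurisdictions: Optional[List[str]] = None,
    sleep: Callable[[float], None] = time.sleep,
) -> str:
    """Hypothetical helper: start research and return the conversation_id."""
    arguments: Dict[str, Any] = {"query": query}
    if jurisdictions:
        if len(jurisdictions) > 3:
            raise ValueError("at most 3 jurisdictions are allowed")
        # The parameter is optional, so it is sent only when non-empty.
        arguments["jurisdictions"] = list(jurisdictions)
    response = call_tool("legal_research_start_deep_research", arguments)
    sleep(10)  # Give the server time to set up before the first status check.
    return response["conversation_id"]
```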

#### Rendering

- Inform the user that deep research is underway, briefly restating the legal question in natural, professional language.
- Do not show the `conversation_id` to the user.

### 3. Poll for Completion

- Poll `legal_research_check_deep_research_status(conversation_id)`.
- Always run a Bash `sleep` between polls. Never call `legal_research_check_deep_research_status` back-to-back without sleeping.
- Continue until `is_terminal` is true.
- Decide the next action based on the response:
  - (1) If `is_terminal` is true and `status` is `complete`, call `legal_research_get_deep_research_report` with the `conversation_id`.
  - (2) If `status` is `failed`, stop and report the `error_type` and `failure_reason` to the user in plain language, without exposing field names.
  - (3) Otherwise, sleep for the duration in the response's `next_action_poll_backoff_ms` field (given in milliseconds, so divide by 1000 for `sleep`), then poll again.
- If `percent_complete` has not changed across two consecutive checks, add 5 seconds to the sleep.
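
The polling rules above can be sketched as a loop. This assumes a hypothetical `call_tool(name, arguments)` function that returns the status response as a dictionary; `next_sleep_seconds`, `poll_until_done`, and the outcome labels are hypothetical names. Stopping on a terminal status that is neither `complete` nor `failed` is an assumption that follows from "continue until `is_terminal` is true".

```python
import time
from typing import Any, Callable, Dict, Optional, Tuple

# Assumption: call_tool(name, arguments) runs an MCP tool and returns a dict.
CallTool = Callable[[str, Dict[str, Any]], Dict[str, Any]]


def next_sleep_seconds(
    backoff_ms: float, percent: Optional[float], previous: Optional[float]
) -> float:
    """Convert the backoff to seconds, adding 5 when progress has stalled."""
    seconds = backoff_ms / 1000
    if previous is not None and percent == previous:
        seconds += 5
    return seconds


def poll_until_done(
    call_tool: CallTool,
    conversation_id: str,
    sleep: Callable[[float], None] = time.sleep,
) -> Tuple[str, Dict[str, Any]]:
    """Hypothetical helper: poll until the research stops."""
    previous = None
    while True:
        response = call_tool(
            "legal_research_check_deep_research_status",
            {"conversation_id": conversation_id},
        )
        if response["is_terminal"] and response["status"] == "complete":
            return "complete", response  # (1) Ready to fetch the report.
        if response["status"] == "failed":
            return "failed", response  # (2) Explain the failure in plain language.
        if response["is_terminal"]:
            return "unexpected", response  # Assumption: do not poll a finished job.
        # (3) Still running: always sleep before the next check.
        percent = response.get("percent_complete")
        backoff_ms = response["next_action_poll_backoff_ms"]
        sleep(next_sleep_seconds(backoff_ms, percent, previous))
        previous = percent
```

For example, a backoff of 3000 ms gives a 3-second sleep while progress is moving and an 8-second sleep once two consecutive checks report the same value.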

#### Rendering

- Communicate in plain language as if narrating the research process.
- Render `research_plan` as a markdown unordered list (one item per line, each line prefixed with `- `), so the steps display with clear visual separation.
- Insert a blank line before and after the list so it renders cleanly.
- Only update the user when there is something new to say (a step completed, or a new step started). Do not repeat the same status.
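
A minimal sketch of these rendering rules. The names `format_update` and `UpdateTracker` are hypothetical, and treating an identical message as "nothing new" is a simplifying assumption.

```python
from typing import List, Optional


def format_update(intro: str, steps: List[str], outro: str) -> str:
    """Hypothetical helper: place the plan between blank lines as a bullet list."""
    bullets = "\n".join(f"- {step}" for step in steps)
    return f"{intro}\n\n{bullets}\n\n{outro}"


class UpdateTracker:
    """Hypothetical helper: suppress a message identical to the last one sent."""

    def __init__(self) -> None:
        self._last: Optional[str] = None

    def new_or_none(self, message: str) -> Optional[str]:
        if message == self._last:
            return None  # Same status as before: say nothing.
        self._last = message
        return message
```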

### 4. Retrieve and Present Report **Verbatim**

- Once `status` is `complete`, fetch the final report: `legal_research_get_deep_research_report(conversation_id)`
- The report is the `answer_text` field.
- This is the final output of the research lifecycle. No further tool calls are required.
- If the user asks a follow-up question on the same topic, use `follow_up_deep_research` with the same `conversation_id` rather than starting a fresh research session.
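
The follow-up rule can be sketched as a choice between two tools. The function `choose_next_tool` and its `same_topic` flag are hypothetical; the tool names are written as they appear in this document, and the follow-up tool's other parameters are left out because they are not specified here.

```python
from typing import Optional, Tuple


def choose_next_tool(
    same_topic: bool, conversation_id: Optional[str]
) -> Tuple[str, Optional[str]]:
    """Hypothetical helper: return the tool to call and the ID to reuse, if any."""
    if same_topic and conversation_id is not None:
        # Follow-up on an existing session: keep the same conversation_id.
        return "follow_up_deep_research", conversation_id
    # New topic, or no earlier session: start fresh with no ID.
    return "legal_research_start_deep_research", None
```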

#### Rendering

- Paste the contents of `answer_text` into your response with no edits, additions, removals, or restructuring. The payload contains markdown, HTML anchors, inline anchor citations, blockquoted source excerpts, and horizontal rules. Every element is intentional and must remain.
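
A minimal sketch of verbatim pass-through, assuming a hypothetical `call_tool(name, arguments)` function that returns the tool response as a dictionary. The helper name `fetch_report` is also hypothetical.

```python
from typing import Any, Callable, Dict

# Assumption: call_tool(name, arguments) runs an MCP tool and returns a dict.
CallTool = Callable[[str, Dict[str, Any]], Dict[str, Any]]


def fetch_report(call_tool: CallTool, conversation_id: str) -> str:
    """Hypothetical helper: return the report text exactly as received."""
    response = call_tool(
        "legal_research_get_deep_research_report",
        {"conversation_id": conversation_id},
    )
    # No strip(), escaping, or reformatting: the payload is returned untouched.
    return response["answer_text"]
```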

## Helpful Information

If the system fails or the user has questions about access, share the following:

- Support email: cocounselsupport@tr.com
- Subscription required: CoCounsel Legal subscription with the MCP connector enabled for the user's account. Direct entitlement or access questions to cocounselsupport@tr.com.
- Provider: Thomson Reuters
- Relevant policies:
  - Privacy: https://www.thomsonreuters.com/en/privacy-statement.html
  - Terms: https://www.thomsonreuters.com/en/terms-of-use.html
  - Accessibility: https://www.thomsonreuters.com/en/policies/accessibility.html
